# merchant-agent/core (package `merchant_agent`)

This package holds everything the merchant agent's three paths agree on. The turn loops live in
`../runtime-messages-api/` and `../runtime-agent-sdk/`; the hosted path's server is in
`../managed-agents/`. A deployment implements `MerchantBackend` and constructs a
`MerchantAgentConfig`; it uses the rest of the package as is.
[`docs/backends.md`](../../docs/backends.md) covers listings with variants and what to return
for a figure the platform cannot supply.
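
A minimal sketch of those two backend conventions: a family listing that carries its variants,
and a missing figure reported as `None` with a `note` instead of a zero. The names `options`,
`variants`, `option_values`, `variant_of`, and `note` come from the `types.py` row of the module
table; their types, along with `SketchListing`, `SketchFigure`, `read_figure`, `listing_id`,
`value`, and the sample data, are hypothetical stand-ins and not the package's API.

```python
from dataclasses import dataclass, field
from typing import Optional


@dataclass
class SketchListing:
    """Hypothetical stand-in for a listing; the real type lives in types.py."""

    listing_id: str  # assumed field name
    options: dict[str, list[str]] = field(default_factory=dict)  # set on a family
    variants: list["SketchListing"] = field(default_factory=list)  # set on a family
    option_values: dict[str, str] = field(default_factory=dict)  # set on a variant
    variant_of: Optional[str] = None  # assumed to hold the family's listing_id


@dataclass
class SketchFigure:
    """Hypothetical stand-in for one figure in a snapshot or series."""

    value: Optional[float]  # assumed field name
    note: Optional[str] = None


def read_figure(row: dict[str, Optional[float]], name: str) -> SketchFigure:
    """Hypothetical helper: return the figure, or None plus a note when it is absent."""
    value = row.get(name)
    if value is None:
        return SketchFigure(None, f"{name} is not supplied by this platform")
    return SketchFigure(value)


# Illustrative data only: one family with a variant per size.
family = SketchListing("tee", options={"size": ["S", "M"]})
family.variants = [
    SketchListing(f"tee-{size}", option_values={"size": size}, variant_of="tee")
    for size in family.options["size"]
]

row = {"orders": 0.0}  # a real zero; "sessions" is missing altogether
orders = read_figure(row, "orders")
sessions = read_figure(row, "sessions")
```

The `is None` check keeps a real zero distinct from a figure the store never reported.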

| Module | Holds |
|---|---|
| `types.py` | Listings (a family's `options`, its `variants` with `option_values` and `variant_of`), snapshots and series (a figure the store cannot supply is `None` with a `note`), `DataLimitation`, alerts, issues, pricing context, campaigns, drafts, `StagedChange`, `MerchantSessionContext`, `MerchantSessionState` |
| `backend.py` | `MerchantBackend`: 8 reads, 5 `stage_*` methods, and `get_pending_changes`, `apply_change`, `discard_change`; optional `execute_analysis_query`, `get_analysis_schema`, `get_merchant_context` |
| `config.py` | `MerchantAgentConfig`: analysis settings and budgets, the `enable_*` system switches, guardrail limits, approval, `stage_shows_preview`, grounding lexicons |
| `prompt.py` | `build_static_system` (cached) and `build_dynamic_context` (fenced, per request) |
| `tools/registry.py` | The tool contracts, in a fixed order; `run_analysis` is added when `enable_analysis` is set |
| `tools/presentation.py` | Payload schemas for the three built-in presentation tools (chips are in `commerce_common`) |
| `enrichment.py` | Metric picks resolved to session values, digest items joined to records, the preview built from the staged record; partial payloads while streaming |
| `changes.py` | `check_guardrails`, run at staging and again at apply, and the in-memory `ChangeLedger` |
| `gates.py` | Listing and campaign provenance, the options hold (a family listing is priced and restocked per variant), the apply and discard gates, the staging reminder's text |
| `grounding.py` | The metrics and queue grounding rules and the `change_requested` detector, for the earlier models |
| `serialization.py` | Tool-result payloads: search header, listing record with variant rows, pricing context, alerts |
| `analysis.py` | The `run_analysis` contract: the delegate's prompt and tools, `check_analysis_sql`, `cap_analysis_table`, the metrics payload derived from an `AnalysisResult` |
| `fencing.py`, `memory.py` | The `merchant_data` fence and the extraction prompt |
| `executor.py` | `MerchantToolExecutor`: one handler per tool over the shared frame; subclassed and passed on as `executor_class`; `build_memory` |
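
The `changes.py` and `gates.py` rows describe a stage, check, apply flow. A minimal sketch of
that flow, with a single guardrail (`max_price_delta_pct`, the cap on a permanent price move) and prices in
integer cents: the check runs at staging and again at apply, and a family listing is held so
that prices are set per variant. `SketchLedger`, `SketchRefusal`, their methods, and the 10%
and 5% limits are hypothetical; they do not mirror the signatures of `check_guardrails` or
`ChangeLedger`.

```python
from itertools import count


class SketchRefusal(Exception):
    """Hypothetical error raised when a guardrail or hold blocks a change."""


class SketchLedger:
    """Hypothetical in-memory ledger of staged price changes."""

    def __init__(self, prices: dict[str, int], families: set[str], max_price_delta_pct: int):
        self.prices = prices  # listing id -> current price in cents
        self.families = families  # ids of family listings
        self.max_price_delta_pct = max_price_delta_pct  # guardrail limit
        self.pending: dict[int, tuple[str, int]] = {}
        self._ids = count(1)

    def _check(self, listing_id: str, new_price: int) -> None:
        # Compare against the limit in force now, using integer arithmetic.
        current = self.prices[listing_id]
        if abs(new_price - current) * 100 > self.max_price_delta_pct * current:
            raise SketchRefusal(f"move exceeds {self.max_price_delta_pct}%")

    def stage(self, listing_id: str, new_price: int) -> int:
        if listing_id in self.families:  # options hold: price a variant instead
            raise SketchRefusal("family listing: choose a variant")
        self._check(listing_id, new_price)  # first check, at staging
        change_id = next(self._ids)
        self.pending[change_id] = (listing_id, new_price)
        return change_id

    def apply(self, change_id: int) -> None:
        listing_id, new_price = self.pending[change_id]
        self._check(listing_id, new_price)  # second check, at apply
        self.prices[listing_id] = new_price
        del self.pending[change_id]  # a refused change stays pending

    def discard(self, change_id: int) -> None:
        del self.pending[change_id]


# Illustrative data only.
ledger = SketchLedger({"tee-S": 2000}, {"tee"}, max_price_delta_pct=10)
change = ledger.stage("tee-S", 2150)  # a 7.5% move passes
ledger.max_price_delta_pct = 5  # the limit tightens before apply
try:
    ledger.apply(change)
    refused = False
except SketchRefusal:
    refused = True  # a 7.5% move is over the 5% limit
```

The second check runs under the config in force at apply, as in the case shown here, so a
change that passed once may no longer be within limits.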

Tests: `pytest merchant-agent/core/tests`.
